# Prompt evaluations

Welcome to Anthropic's comprehensive prompt evaluations course. Across nine lessons, you will learn how to write human-graded, code-graded, and model-graded evaluations and add them to your Anthropic API workflows. We recommend starting with the [Evaluations 101](./01_intro_to_evals/01_intro_to_evals.ipynb) lesson and working through the rest in order, as each lesson builds on key concepts from the previous ones.

## Table of contents
1. [Evaluations 101](./01_intro_to_evals/01_intro_to_evals.ipynb)
2. [Writing human-graded evals with Anthropic's Workbench](./02_workbench_evals/02_workbench_evals.ipynb)
3. [Writing simple code-graded evals](./03_code_graded_evals/03_code_graded.ipynb)
4. [Writing a classification eval](./04_code_graded_classification_evals/04_code_graded_classification_evals.ipynb)
5. [Promptfoo for evals: an introduction](./05_prompt_foo_code_graded_animals/lesson.ipynb)
6. [Writing classification evals with promptfoo](./06_prompt_foo_code_graded_classification/lesson.ipynb)
7. [Custom graders with promptfoo](./07_prompt_foo_custom_graders/lesson.ipynb)
8. [Model-graded evals with promptfoo](./08_prompt_foo_model_graded/lesson.ipynb)
9. [Custom model-graded evals with promptfoo](./09_custom_model_graded_prompt_foo/lesson.ipynb)
